# Issue & Contribution Guidelines

Thank you for your interest in contributing to Claude Cookbooks! This guide helps you understand what types of contributions we welcome and how to make them effectively.

## Before You Open an Issue

1. **Search existing issues** - Your question may already be answered, or your bug already reported
2. **Check the docs** - Many questions are answered in the [Claude Documentation](https://docs.claude.com)
3. **Review [CONTRIBUTING.md](../CONTRIBUTING.md)** - It covers development setup and contribution guidelines

## Issue Types

### Bug Reports

Use bug reports for:
- Broken links or missing files
- Code that doesn't execute properly
- Incorrect or outdated information
- Missing dependencies or setup issues

**Good bug reports include:**
- The specific file or notebook affected
- Steps to reproduce the issue
- Expected vs. actual behavior
- Your environment (Python version, OS)
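
One way to gather the environment details is a short script like this minimal sketch, which prints a Markdown list you can paste into the issue. The helper name `environment_summary` is hypothetical, and including the `anthropic` package version is an assumption about what is useful rather than a requirement of these guidelines.

```python
import platform
from importlib import metadata


# Hypothetical helper for illustration; not part of the repository.
# Assumption: the `anthropic` package version is relevant to your report.
def environment_summary(packages=("anthropic",)):
    """Return a Markdown list of the Python version, OS, and package versions."""
    lines = [
        f"- Python: {platform.python_version()}",
        f"- OS: {platform.platform()}",
    ]
    for name in packages:
        try:
            version = metadata.version(name)
        except metadata.PackageNotFoundError:
            # A missing package is worth reporting for dependency or setup issues.
            version = "not installed"
        lines.append(f"- {name}: {version}")
    return "\n".join(lines)


print(environment_summary())
```

Run it in the same environment or notebook kernel where the problem occurs, so the reported versions match the ones that failed.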

### Cookbook Proposals

We welcome proposals for new cookbooks that demonstrate Claude's capabilities. Before proposing one, review the following criteria.

**We're looking for:**
- Notebooks that showcase Claude API/SDK capabilities directly
- Practical, real-world use cases
- Clear educational value with problem-focused learning
- Self-contained examples that users can run immediately

**We generally don't accept:**
- Ports of external frameworks or projects to the SDK
- Notebooks that primarily promote external tools or services
- Content that duplicates existing official documentation
- Proposals without concrete implementation plans

**Strong proposals include:**
1. **Problem statement** - What problem does this solve for users?
2. **Claude capabilities** - Which API/SDK features does this demonstrate?
3. **Learning objectives** - What will users learn?
4. **Outline** - High-level structure of the proposed notebook
5. **Differentiation** - How is this different from existing cookbooks?

### Questions & Help

For usage questions:
- **API/SDK questions**: Check the [Claude Documentation](https://docs.claude.com) first
- **General help**: Join our [Discord Community](https://anthropic.com/discord)
- **Specific cookbook issues**: Open an issue referencing the notebook

### Community Projects & Resources

Want to share a project you've built with Claude? The best places to showcase your work are:
- **Discord**: Share in the **#share-your-project** channel on our [Discord](https://anthropic.com/discord)
- **Reddit**: Post to the [r/ClaudeAI](https://reddit.com/r/ClaudeAI) community

These communities are great for getting feedback and connecting with other developers.

## Response Expectations

- **Bug reports**: We aim to triage them within a few days
- **Proposals**: We review them periodically; complex proposals may take longer
- **Questions**: Consider asking on Discord for faster community responses
- **PRs**: See the PR review process in [CONTRIBUTING.md](../CONTRIBUTING.md)

## What Happens After You Submit

1. **Triage** - We'll label and categorize your issue
2. **Discussion** - We may ask clarifying questions
3. **Decision** - For proposals, we'll indicate whether the idea fits our roadmap
4. **Action** - Accepted items are scheduled for work or PR review

## Contributing Code

Ready to contribute? See [CONTRIBUTING.md](../CONTRIBUTING.md) for:
- Development setup instructions
- Code quality standards
- PR guidelines
- Testing requirements

## Getting Help

- **Documentation**: [docs.claude.com](https://docs.claude.com)
- **Discord**: [anthropic.com/discord](https://anthropic.com/discord)
- **API Status**: [status.anthropic.com](https://status.anthropic.com)

## Code of Conduct

We expect all contributors to be respectful and constructive. Issues that are spam, are off-topic, or violate community standards may be closed without a response.

---

Thank you for helping improve Claude Cookbooks!
