# Pull Request

## Description

<!-- Describe clearly and in detail what this pull request changes and why. -->
<!-- For cookbook contributions, explain what the cookbook demonstrates and why it's valuable. -->

## Type of Change

<!-- Check all that apply by replacing [ ] with [x]. -->

- [ ] New cookbook
- [ ] Bug fix (fixes an issue in an existing cookbook)
- [ ] Documentation update
- [ ] Code quality improvement (refactoring, optimization)
- [ ] Dependency update
- [ ] Other (please describe):

## Cookbook Checklist (if applicable)

<!-- Complete this section for new cookbooks or significant updates to existing ones. -->

- [ ] Cookbook has a clear, descriptive title
- [ ] Cookbook includes a problem statement or use case description
- [ ] Code is well-commented and easy to follow
- [ ] Cookbook includes expected outputs or results
- [ ] Cookbook has an entry in `registry.yaml` (run `/add-registry <notebook-path>` or add the entry manually)

## Testing

<!-- Describe how you tested your changes. -->

- [ ] I have tested this cookbook or change locally
- [ ] All notebook cells execute without errors

## Additional Context

<!-- Add any other context, screenshots, or information about the pull request here. -->
<!-- Link to related issues, documentation, or discussions. -->

---

**Note:** Pull requests that do not follow these guidelines or that lack sufficient detail may be closed. This helps us maintain high-quality, useful cookbooks for the community. If you're unsure about any requirement, please open an issue to discuss it before submitting a PR.
